# settings.json examples

Example `settings.json` files and fragments covering permissions, environment variables, hook registration, and model and tool preferences. Each example has its own folder, with a README based on [`_template/README.md`](../../_template/README.md) that explains the choices it makes.
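
As a rough orientation, here is a minimal sketch of how these areas might sit together in one file. It is not one of the examples in this folder. The key names, the permission rule syntax, the `sonnet` model alias, and the `$CLAUDE_PROJECT_DIR` variable are assumptions to check against the official reference. The `npm run lint` command, the `HYPOTHETICAL_LOG_LEVEL` variable, and the `hypothetical-format.sh` script are placeholders. JSON has no comment syntax, so the last two are marked as hypothetical in their names.

```json
{
  "model": "sonnet",
  "permissions": {
    "allow": ["Bash(npm run lint)"],
    "deny": ["Read(./.env)"]
  },
  "env": {
    "HYPOTHETICAL_LOG_LEVEL": "debug"
  },
  "hooks": {
    "PostToolUse": [
      {
        "matcher": "Edit|Write",
        "hooks": [
          {
            "type": "command",
            "command": "\"$CLAUDE_PROJECT_DIR\"/.claude/hooks/hypothetical-format.sh"
          }
        ]
      }
    ]
  }
}
```

Under those assumptions, the file selects a model, pre-approves one exact shell command, blocks reads of `.env`, sets one environment variable, and runs a script after file edits. A fragment would typically contain only one of these top-level keys, ready to merge into an existing file.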

See the [Claude Code settings documentation](https://docs.claude.com/en/docs/claude-code/settings) for the full reference.
